# Product Legal Currency Watch

**Last verified: 2026-05-10.**

> **⚠️ Staleness check.** If the last-verified date above is more than 90 days old, treat this file as stale and verify each entry before relying on it. A stale watch list is worse than no watch list because it looks current while being wrong. A skill that reads this file should check the last-verified date first. If the file is stale, the skill should say: "The currency watch was last verified [date], [N] months ago. I'm using it as a checklist of areas to search, not as a source of current status." When you update any entry, also update the last-verified date at the top.
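
The staleness check can be sketched in code. This is a minimal sketch, not how any particular skill implements it: the name `staleness_notice` is hypothetical, and it assumes the date line keeps its current `**Last verified: YYYY-MM-DD.**` form and that `[N]` months is approximated as whole 30-day periods.

```python
import re
from datetime import date
from typing import Optional

STALE_AFTER_DAYS = 90  # threshold stated in the staleness check

# Assumption: the date line keeps its bold "Last verified: YYYY-MM-DD." form.
LAST_VERIFIED = re.compile(r"\*\*Last verified: (\d{4}-\d{2}-\d{2})\.\*\*")


def staleness_notice(text: str, today: date) -> Optional[str]:
    """Hypothetical helper: return the stale-file notice, or None if current."""
    match = LAST_VERIFIED.search(text)
    if match is None:
        # A missing date must not be mistaken for a current file.
        raise ValueError("no last-verified date found")

    verified = date.fromisoformat(match.group(1))
    age_days = (today - verified).days
    if age_days <= STALE_AFTER_DAYS:  # stale only when MORE than 90 days old
        return None

    months = age_days // 30  # assumption: a month is a whole 30-day period
    return (
        f"The currency watch was last verified {verified.isoformat()}, "
        f"{months} months ago. I'm using it as a checklist of areas to "
        "search, not as a source of current status."
    )


header = "**Last verified: 2026-05-10.**"
print(staleness_notice(header, date(2026, 8, 8)))  # day 90: prints None
print(staleness_notice(header, date(2026, 8, 9)))  # day 91: prints the notice
```

Passing `today` as an argument instead of reading the clock inside the function keeps the 90-day boundary easy to check.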

Product and consumer protection law changes often. These are the areas most likely to have changed since model training:

## Children's online safety

- **COPPA 2025 amendments (compliance deadline April 22, 2026):** biometric identifiers and government IDs are now "personal information"; separate consent is required for third-party disclosure tied to targeted advertising; an information security program is mandatory; indefinite retention is prohibited.
- **Age-appropriate design codes (AADCs):** the UK AADC is in force. The California AADC (AB 2273) is enjoined; verify the current status of *NetChoice v. Bonta*. Multiple other US state AADC-style laws are pending or in force.
- **Kids Online Safety Act (KOSA) / federal children's online safety bills:** status changes frequently; check it each time.

## Platform and intermediary liability

- **EU Digital Services Act (DSA) enforcement ramping up:** €120M fine against X (Dec 2025); formal Snapchat investigation (March 2026); TikTok and adult-platform preliminary findings (April 2026). If the product serves EU users, treat DSA obligations as actively enforced.
- **Section 230 status:** SCOTUS has taken cases in this area; check the latest developments. Any reliance on §230 for AI-generated content is contested.

## FTC §5 and dark patterns

- **FTC v. Humor Rainbow/OkCupid (March 2026):** undisclosed training-data sharing as a §5 violation.
- **Dark patterns / negative option:** verify the current status of the FTC "click to cancel" rule.
- **Endorsement Guides (updated 2023):** cover influencer disclosure, fake reviews, and testimonials.
- **AMG Capital (2021):** FTC Act §13(b) does NOT authorize monetary relief, so the FTC must use §19 or its administrative process. This changes the settlement calculus.

## AI transparency and synthetic content

- **EU AI Act transparency obligations:** now on a shortened timeline (grace period cut to 3 months per the Digital Omnibus; deadline Dec 2, 2026).
- **US state AI disclosure laws:** NE LB 525 (chatbot disclosure to minors), CA AB 2013 (training data disclosure), and others.
- **FTC guidance on AI-generated content and deceptive claims:** verify current status.

## How to use this file

When a launch review cites a rule, effective date, or enforcement posture, it should note: "This area moves — verify at [source]. See `references/currency-watch.md`."

**This file goes stale.** Current as of May 2026. Update when you notice drift.
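
This file carries its date in two places, the last-verified line at the top and the "Current as of" note here, so an update can leave them out of step. One way to change both together is sketched here; the name `stamp_verified` is hypothetical, and the sketch assumes both lines keep their current wording and that month names are in English.

```python
import re
from datetime import date


def stamp_verified(text: str, verified: date) -> str:
    """Hypothetical helper: set both date markers to the given date."""
    # Assumption: the top line reads "**Last verified: YYYY-MM-DD.**".
    text, top = re.subn(
        r"(\*\*Last verified: )\d{4}-\d{2}-\d{2}",
        lambda m: m.group(1) + verified.isoformat(),
        text,
        count=1,  # touch only the first occurrence
    )
    # Assumption: the closing note reads "Current as of <Month> <YYYY>",
    # and %B yields an English month name (true in the default C locale).
    text, bottom = re.subn(
        r"(Current as of )[A-Z][a-z]+ \d{4}",
        lambda m: m.group(1) + verified.strftime("%B %Y"),
        text,
        count=1,
    )
    if top != 1 or bottom != 1:
        # Refuse a partial update rather than leave the two dates disagreeing.
        raise ValueError("expected both date markers")
    return text


sample = "**Last verified: 2026-05-10.**\n\nCurrent as of May 2026."
print(stamp_verified(sample, date(2026, 9, 1)))
```

Run it only after the entries have actually been re-verified; moving the date alone hides staleness instead of fixing it.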
